---
name: first-run
description: Guide a new user through their first computer-use agent run (env check, safe browser-only task, then open the trajectory viewer).
---

# First run

Walk the user through running this demo for the first time. Be conversational
and pause for confirmation between phases; the goal is that they understand
what each step does, not just that the commands succeed.

## 0. Orient

Briefly say what is about to happen: you will check their setup, run one safe
browser-only task that does **not** touch their mouse or keyboard, and then
open the trajectory viewer so they can see what the model saw.

## 1. Environment check

> **Never read the contents of `.env`.** Do not `cat`, `grep` (without `-q`),
> `Read`, or otherwise display it: the user's API key must never appear in
> this conversation or in your context. Only check that the key is *present*.

- Confirm a virtual environment is active:
  `python -c "import sys; print('venv' if sys.prefix != sys.base_prefix else 'no venv')"`.
  Then confirm dependencies are installed:
  `python -c "import computer_use, playwright; print('ok')"`. If that import
  fails, point them at the **Installation** section of `README.md` and stop.
- Confirm `.env` exists and the API key is set, without ever printing the key:
  `[ -f .env ] && grep -q '^ANTHROPIC_API_KEY=.' .env && echo 'API key: set' || echo 'API key: missing'`
  If the key is missing and `.env` does not exist yet, copy `.env.example` to
  `.env` (never overwrite an existing `.env`). Then ask the user to open `.env`
  in their own editor and paste their key into it (do **not** ask them to paste
  the key into chat, and do not edit `.env` for them). Wait until they confirm.
- Run the macOS permission preflight non-fatally:
  `python -c "from computer_use.preflight import check_and_warn; check_and_warn(require=False)"`
  and explain any warnings. These permissions (Screen Recording and
  Accessibility) are only needed for the desktop `computer` tool, which the
  first task does not use, so it is fine to continue without them for now.
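
The `.env` steps above can be sketched as two small helpers that rely only on
exit codes, so the key is never printed. `seed_env` and `api_key_status` are
hypothetical names, not part of this repo.

```bash
# Hypothetical helper: copy the template only if the env file does not exist.
seed_env() {
  local env_file="${1:-.env}" template="${2:-.env.example}"
  [ -e "$env_file" ] || cp "$template" "$env_file"
}

# Hypothetical helper: report key status. grep -q prints no contents.
api_key_status() {
  local env_file="${1:-.env}"
  if [ ! -f "$env_file" ] || ! grep -q '^ANTHROPIC_API_KEY=.' "$env_file"; then
    echo 'API key: missing'
  else
    echo 'API key: set'
  fi
}

api_key_status
```

Run `seed_env` when the status is `missing`, then rerun `api_key_status` after
the user says they have pasted their key.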

## 2. Run a safe browser-only task

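Explain that this task uses only the headless browser tool, so nothing on
their screen will move. The `CU_ENABLE_COMPUTER_USE_TOOLS=false` prefix turns
off the desktop tool for this one command only; it does not persist in the
shell. Then run: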

```bash
CU_ENABLE_COMPUTER_USE_TOOLS=false python -m computer_use \
  "Navigate to https://en.wikipedia.org/wiki/Special:Random three times, \
   take a screenshot each time, then summarize what you saw."
```

While it runs, narrate what the streamed output means (dim thinking text, the
cyan tool-call lines, the yellow tool-result lines, the `[usage]` line). When
it finishes, point out the `trajectory: runs/...` path that was printed.

## 3. Open the trajectory viewer

```bash
python -m streamlit run dev_ui/trajectory_viewer/app.py
```

Tell them to pick the newest run in the sidebar, expand the **System prompt**
section to see exactly what the model was told, and scroll through the turns
to see each screenshot inline.
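
Streamlit keeps running in the foreground until it is stopped, which blocks
the shell while you are still guiding the user. One possible approach is to
start it in the background and poll until it answers. `wait_for`,
`start_viewer`, and the log path are hypothetical; the sketch assumes `curl` is
installed and port 8501 (Streamlit's default) is free.

```bash
# Hypothetical helper: retry a command up to N times, one second apart.
wait_for() {
  local tries=$1
  shift
  while [ "$tries" -gt 0 ]; do
    if "$@"; then return 0; fi
    tries=$((tries - 1))
    sleep 1
  done
  return 1
}

# Hypothetical helper: launch the viewer in the background, then wait for it.
# Assumptions: curl is installed, port 8501 is free, log path is arbitrary.
start_viewer() {
  python -m streamlit run dev_ui/trajectory_viewer/app.py \
    --server.headless true --server.port 8501 \
    >"${TMPDIR:-/tmp}/trajectory_viewer.log" 2>&1 &
  local pid=$!
  if wait_for 30 curl -fs -o /dev/null http://localhost:8501; then
    echo "viewer ready at http://localhost:8501 (stop with: kill $pid)"
  else
    echo "viewer did not respond; check the log" >&2
    return 1
  fi
}
```

Headless mode stops Streamlit from opening a browser tab itself, so after
`start_viewer` succeeds, give the user the printed URL.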

## 4. Next steps

Offer two follow-ups and let them choose:

- **Try the desktop tool**: once Screen Recording and Accessibility are
  granted, run `python -m computer_use "open TextEdit and type hello world"`.
  Before running it, warn them that, unlike the first task, this one will move
  their real mouse and type on their real keyboard.
- **Explore the dev UIs**: the tool panel, started with
  `python -m uvicorn dev_ui.tool_panel.server:app --reload`, lets them call
  each tool by hand without the model in the loop.
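
For the desktop follow-up, a rough sketch the user could run in their own
terminal repeats the preflight and then asks for explicit consent. `confirm`
and `run_desktop_demo` are hypothetical names; the two `python` commands are
the ones from this guide.

```bash
# Hypothetical helper: succeed only if the user types exactly "yes".
confirm() {
  local answer
  printf '%s [yes/no] ' "$1" >&2
  read -r answer || return 1 # end of input counts as "no"
  [ "$answer" = "yes" ]
}

# Hypothetical wrapper: show permission warnings, ask, then run the task.
run_desktop_demo() {
  python -c "from computer_use.preflight import check_and_warn; check_and_warn(require=False)"
  confirm "This will move your real mouse and keyboard. Continue?" || return 1
  python -m computer_use "open TextEdit and type hello world"
}
```

Anything other than `yes` cancels the run, so the default is to leave the
desktop alone.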

End by pointing at the **Configuration** and **Effective caching and context
pruning** sections of `README.md` for the deeper material.
